# Connectors

## How tool references work

Plugin files use `~~category` as a placeholder for whatever tool the user connects in that category. For example, `~~support platform` might mean Intercom, Zendesk, or any other support tool with an MCP server.

Plugins are **tool-agnostic**: they describe workflows in terms of categories (support platform, CRM, chat, etc.) rather than specific products. The `.mcp.json` file pre-configures specific MCP servers, but any other MCP server in the same category works in their place.
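
As a rough sketch, switching products within a category amounts to replacing one server entry in the config. The `mcpServers` layout, the `type` and `url` fields, the entry names, the `example.com` URLs, and the `swap_server` helper are all assumptions for illustration; the plugin's actual `.mcp.json` may differ.

```python
import json

# Assumed layout of .mcp.json; entry names and URLs are placeholders, not real endpoints.
default_config = json.loads("""
{
  "mcpServers": {
    "intercom": {"type": "http", "url": "https://intercom.example.com/mcp"},
    "slack": {"type": "http", "url": "https://slack.example.com/mcp"}
  }
}
""")


def swap_server(config: dict, old: str, new: str, entry: dict) -> dict:
    """Hypothetical helper: return a new config with one server replaced by another."""
    # Keep every server except the one being replaced; the input is not modified.
    servers = {name: spec for name, spec in config["mcpServers"].items() if name != old}
    servers[new] = entry
    return {**config, "mcpServers": servers}


# Use Zendesk instead of Intercom for the support platform category.
updated = swap_server(
    default_config,
    old="intercom",
    new="zendesk",
    entry={"type": "http", "url": "https://zendesk.example.com/mcp"},
)
print(json.dumps(updated, indent=2))
```

Only the config changes. Workflow text that refers to `~~support platform` needs no edits.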

## Connectors for this plugin

| Category | Placeholder | Included servers | Other options |
|----------|-------------|-----------------|---------------|
| Chat | `~~chat` | Slack | Microsoft Teams |
| Email | `~~email` | Microsoft 365 | — |
| Cloud storage | `~~cloud storage` | Microsoft 365 | — |
| Support platform | `~~support platform` | Intercom | Zendesk, Freshdesk, HubSpot Service Hub |
| CRM | `~~CRM` | HubSpot | Salesforce, Pipedrive |
| Knowledge base | `~~knowledge base` | Guru, Notion | Confluence, Help Scout |
| Project tracker | `~~project tracker` | Atlassian (Jira/Confluence) | Linear, Asana |
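
One way to read the table is as a lookup from placeholder to known servers, which makes it easy to see which categories a given setup leaves unconnected. In this sketch the data comes from the table, while the `uncovered_placeholders` helper and the sample set of connected tools are hypothetical.

```python
# Included servers and other options from the table, merged per placeholder.
CONNECTORS: dict[str, set[str]] = {
    "~~chat": {"Slack", "Microsoft Teams"},
    "~~email": {"Microsoft 365"},
    "~~cloud storage": {"Microsoft 365"},
    "~~support platform": {"Intercom", "Zendesk", "Freshdesk", "HubSpot Service Hub"},
    "~~CRM": {"HubSpot", "Salesforce", "Pipedrive"},
    "~~knowledge base": {"Guru", "Notion", "Confluence", "Help Scout"},
    "~~project tracker": {"Atlassian (Jira/Confluence)", "Linear", "Asana"},
}


def uncovered_placeholders(connected: set[str]) -> list[str]:
    """Hypothetical helper: list placeholders that no connected, listed server covers."""
    return [
        placeholder
        for placeholder, servers in CONNECTORS.items()
        if servers.isdisjoint(connected)
    ]


# Hypothetical setup; Microsoft 365 covers both email and cloud storage.
print(uncovered_placeholders({"Slack", "Microsoft 365", "Zendesk", "Notion"}))
# ['~~CRM', '~~project tracker']
```

The check only knows the servers named in the table, so an unlisted server would need to be added to its category's set to count as coverage.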
