# Customer Support Plugin

A customer support plugin designed primarily for [Cowork](https://claude.com/product/cowork), Anthropic's agentic desktop application, though it also works in Claude Code. It provides ticket triage, escalation management, response drafting, customer research, and knowledge base (KB) authoring for support teams.

## Installation

```
claude plugin marketplace add anthropics/knowledge-work-plugins
claude plugin install customer-support@knowledge-work-plugins
```

## What It Does

This plugin turns Claude into a customer support co-pilot. It helps you:

- **Triage incoming tickets** with structured categorization, priority assessment, and routing recommendations
- **Research customer questions** by synthesizing information from multiple sources into an answer with a confidence score
- **Draft professional responses** tailored to the situation, urgency, and communication channel
- **Package escalations** with full context, reproduction steps, and business impact for engineering or product
- **Write KB articles** from resolved issues to reduce future ticket volume

## Commands

| Command | Description |
|---|---|
| `/triage` | Categorize, prioritize, and route a support ticket or customer issue |
| `/research` | Research a customer question or topic across multiple sources |
| `/draft-response` | Draft a customer-facing response for any situation |
| `/escalate` | Package an escalation for engineering, product, or leadership |
| `/kb-article` | Draft a knowledge base article from a resolved issue |

## Skills

| Skill | Description |
|---|---|
| `ticket-triage` | Category taxonomy, priority framework (P1-P4), routing rules, duplicate detection |
| `customer-research` | Multi-source research methodology, source prioritization, answer synthesis |
| `response-drafting` | Communication best practices, tone guidelines, templates for common scenarios |
| `escalation` | Escalation tiers, structured escalation format, impact assessment, follow-up cadence |
| `knowledge-management` | Article structure standards, writing for searchability, review cadence, maintenance |

## Data Sources

> If you see unfamiliar placeholders or need to check which tools are connected, see [CONNECTORS.md](CONNECTORS.md).

Connect your support platform, knowledge base, and communication tools so Claude can pull customer context directly. Without them, you provide that context manually.

**Included MCP (Model Context Protocol) connections:**
- Chat (Slack) for internal discussions and customer channel context
- Support platform (Intercom) for ticket history and customer conversations
- CRM (HubSpot) for account details and contact information
- Knowledge base (Guru, Notion) for internal documentation and runbooks
- Project tracker (Atlassian) for bug reports and feature requests
- Email and cloud storage (Microsoft 365) for customer correspondence

**Additional options:**
- See [CONNECTORS.md](CONNECTORS.md) for alternative tools in each category

## Example Workflows

### Triaging an Incoming Ticket

```
You: /triage Customer says their dashboard has been showing a blank
     page since this morning — they're on the Enterprise plan

Claude: Analyzing the issue...

## Triage: Dashboard blank page — Enterprise customer

**Category:** Bug
**Priority:** P2 — High (core feature broken, enterprise customer)
**Product area:** Dashboard / Frontend

### Routing Recommendation
Route to: Tier 2 Support (investigate browser/account specifics,
then escalate to Engineering if reproducible)

### Suggested Initial Response
[Draft acknowledging the issue, asking clarifying questions
about browser and any recent changes, offering status page link]
```

### Researching a Customer Question

```
You: /research Does our platform support SSO with Okta?

Claude: Let me check across available sources...

[Searches docs, knowledge base, previous conversations,
 and web sources — synthesizes answer with confidence
 level and source attribution]
```
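
One way to picture an answer with a confidence level and source attribution is a weighted vote across sources. This is a sketch of that idea, not the plugin's method: the four source types come from the example, while the weights, thresholds, `synthesize` function, and sample findings are all assumptions.

```python
from collections import defaultdict

# Assumed weights: sources closer to official documentation count for more.
SOURCE_WEIGHT = {"docs": 4, "knowledge base": 3, "previous conversations": 2, "web": 1}


def synthesize(findings: list[tuple[str, str]]) -> dict:
    """Pick the best-supported answer from (source, answer) pairs."""
    if not findings:
        return {"answer": None, "confidence": "low", "sources": []}

    scores = defaultdict(int)
    sources = defaultdict(list)
    for source, answer in findings:
        scores[answer] += SOURCE_WEIGHT[source]
        sources[answer].append(source)

    best = max(scores, key=scores.get)
    share = scores[best] / sum(scores.values())

    # Assumed thresholds: confidence needs both agreement and enough weight.
    if share >= 0.8 and scores[best] >= 4:
        confidence = "high"
    elif share > 0.5 and scores[best] >= 2:
        confidence = "medium"
    else:
        confidence = "low"
    return {"answer": best, "confidence": confidence, "sources": sources[best]}


# Hypothetical findings, not real research results.
print(synthesize([("docs", "yes"), ("knowledge base", "yes"), ("web", "no")]))
# {'answer': 'yes', 'confidence': 'high', 'sources': ['docs', 'knowledge base']}
```

Requiring a minimum weight as well as agreement keeps a single uncontested web result from being reported as high confidence.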

### Packaging an Escalation

```
You: /escalate API returning 500 errors intermittently — 3
     Enterprise customers reported this week

Claude: I'll gather context and build the escalation brief...

[Pulls ticket history, identifies affected accounts,
 structures reproduction steps, assesses business impact,
 and generates a structured escalation for engineering]
```
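
As a rough illustration of how affected accounts, reproduction steps, and business impact fit together in one brief, here is a minimal sketch. The headings are a subset of the plugin's escalation brief format; the `build_escalation` function and the account names are this example's own.

```python
def build_escalation(
    summary: str, accounts: list[str], repro_steps: list[str], impact: str
) -> str:
    """Render part of a Markdown escalation brief."""
    if repro_steps:
        steps = [f"{i}. {step}" for i, step in enumerate(repro_steps, start=1)]
    else:
        # State the gap explicitly instead of leaving the section empty.
        steps = ["Not yet reproduced."]

    return "\n".join([
        f"## ESCALATION: {summary}",
        "",
        "### Impact",
        f"- **Customers affected:** {len(accounts)} (" + ", ".join(accounts) + ")",
        f"- **Workflow impact:** {impact}",
        "",
        "### Reproduction Steps",
        *steps,
    ])


# Hypothetical account names.
brief = build_escalation(
    summary="API returning 500 errors intermittently",
    accounts=["Account A", "Account B", "Account C"],
    repro_steps=[],
    impact="Customers can't reliably complete API requests",
)
print(brief)
```

For an intermittent error, "Not yet reproduced" tells engineering that the steps are still missing rather than forgotten.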

### Drafting a Response

```
You: /draft-response Customer escalation — their integration
     has been down for 2 days and they're frustrated

Claude: [Generates empathetic, professional response acknowledging
 the frustration, taking ownership, providing a clear action
 plan with timeline, and offering a call]
```
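
The four parts of that response (acknowledgment, ownership, action plan with timeline, offer of a call) can be sketched as a simple template. The wording, the `draft_response` function, and the sample actions are assumptions; Claude tailors its drafts to the situation rather than filling in fixed text like this.

```python
def draft_response(issue: str, actions: list[tuple[str, str]]) -> str:
    """Assemble a reply from (action, deadline) pairs, using assumed wording."""
    # Refuse to draft a plan that is empty or has a step without a deadline.
    if not actions or any(not deadline for _, deadline in actions):
        raise ValueError("every action needs a deadline")

    plan = "\n".join(f"- {action} ({deadline})" for action, deadline in actions)
    return "\n\n".join([
        f"I'm sorry that {issue}. I understand how frustrating that is.",
        "I'm taking ownership of this until it's resolved.",
        f"Here's what happens next:\n{plan}",
        "Would a call help? I'm happy to set one up.",
    ])


# Hypothetical actions and deadlines.
reply = draft_response(
    "your integration has been down for 2 days",
    [("Escalate to engineering", "today"), ("Send you a status update", "tomorrow")],
)
print(reply)
```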

### Writing a KB Article

```
You: /kb-article How to configure webhook notifications —
     just resolved this for the third customer this month

Claude: [Generates a structured how-to article with prerequisites,
 step-by-step instructions, verification steps, and common
 issues — optimized for search]
```
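
A quick way to see that structure is a check that a draft contains each expected section. The four sections follow the example above; their exact heading text, the `missing_sections` function, and the sample draft are assumptions, not part of the plugin.

```python
# Assumed heading text for the sections of a how-to article.
REQUIRED_SECTIONS = ["Prerequisites", "Steps", "Verification", "Common Issues"]


def missing_sections(article: str) -> list[str]:
    """Return required sections that have no level-2 Markdown heading."""
    headings = {
        line[3:].strip().lower()
        for line in article.splitlines()
        if line.startswith("## ")
    }
    return [name for name in REQUIRED_SECTIONS if name.lower() not in headings]


# Hypothetical draft with headings only.
draft = "# How to configure webhook notifications\n## Prerequisites\n## Steps\n"
print(missing_sections(draft))
# ['Verification', 'Common Issues']
```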

## Configuration

The plugin works out of the box with the included MCP connections. To give Claude more customer context, connect additional data sources in your Claude settings:

1. **Support platform**: Add your ticketing system for ticket history and customer context
2. **Knowledge base**: Add your wiki for internal documentation and existing KB articles
3. **Project tracker**: Add your issue tracker for bug reports and feature requests
4. **CRM**: Add your CRM for account details and contact information

Without these connections, the plugin asks you to provide context manually and offers frameworks and templates that you can fill in with your own data.
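
As a sketch of that fallback, the snippet below lists the context you would likely need to supply by hand for each unconnected source. The categories and their context come from the list above; the `manual_context_needed` function is hypothetical and not a plugin API.

```python
# Context each data source supplies when it is connected.
CONTEXT_BY_SOURCE = {
    "Support platform": "ticket history and customer context",
    "Knowledge base": "internal documentation and existing KB articles",
    "Project tracker": "bug reports and feature requests",
    "CRM": "account details and contact information",
}


def manual_context_needed(connected: set[str]) -> list[str]:
    """Hypothetical helper: return the context for every unconnected source."""
    return [
        context
        for source, context in CONTEXT_BY_SOURCE.items()
        if source not in connected
    ]


print(manual_context_needed({"Support platform", "Knowledge base", "CRM"}))
# ['bug reports and feature requests']
```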
